# Claude Code Security Reviewer

> [!NOTE]
> We recommend using the [Claude Security plugin's GitHub Action](https://code.claude.com/docs/en/claude-security#scan-pull-requests-in-github-actions) instead of this action.

A GitHub Action that uses Anthropic's Claude Code to review pull requests for security vulnerabilities. It analyzes code changes semantically and in context rather than by pattern matching alone. See our [blog post](https://www.anthropic.com/news/automate-security-reviews-with-claude-code) for more details.

## Features

- **AI-Powered Analysis**: Uses Claude's reasoning to detect security vulnerabilities
- **Diff-Aware Scanning**: Analyzes only the files changed in a PR
- **PR Comments**: Automatically comments on PRs with security findings
- **Contextual Understanding**: Goes beyond pattern matching to understand code semantics
- **Language Agnostic**: Works with any programming language
- **False Positive Filtering**: Drops low-impact and likely false findings so reviews focus on real vulnerabilities

## Quick Start

Store your Claude API key as a repository secret named `CLAUDE_API_KEY`, then add this to your repository's `.github/workflows/security.yml`:

```yaml
name: Security Review

permissions:
  pull-requests: write  # Needed for leaving PR comments
  contents: read

on:
  pull_request:

jobs:
  security:
    runs-on: ubuntu-latest
    steps:
      - uses: actions/checkout@v4
        with:
          ref: ${{ github.event.pull_request.head.sha || github.sha }}
          fetch-depth: 2
      
      - uses: anthropics/claude-code-security-review@main
        with:
          comment-pr: true
          claude-api-key: ${{ secrets.CLAUDE_API_KEY }}
```

## Security Considerations

This action is not hardened against prompt injection attacks and should only be used to review trusted PRs. We recommend [configuring your repository](https://docs.github.com/en/repositories/managing-your-repositorys-settings-and-features/enabling-features-for-your-repository/managing-github-actions-settings-for-a-repository#controlling-changes-from-forks-to-workflows-in-public-repositories) with the "Require approval for all external contributors" option so that workflows on external PRs run only after a maintainer has reviewed them.
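
If you would rather not run the action on external code at all, one option is to skip PRs opened from forks. This is a minimal sketch of a replacement for the `jobs` section in the Quick Start workflow, assuming you trust everyone who can push branches to your repository:

```yaml
jobs:
  security:
    # Assumption: branches in this repository are trusted, so only fork PRs are skipped
    if: github.event.pull_request.head.repo.full_name == github.repository
    runs-on: ubuntu-latest
    steps:
      - uses: actions/checkout@v4
        with:
          ref: ${{ github.event.pull_request.head.sha || github.sha }}
          fetch-depth: 2

      - uses: anthropics/claude-code-security-review@main
        with:
          comment-pr: true
          claude-api-key: ${{ secrets.CLAUDE_API_KEY }}
```

The condition limits whose code is reviewed; it does not make the action resistant to prompt injection.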

## Configuration Options

### Action Inputs

| Input | Description | Default | Required |
|-------|-------------|---------|----------|
| `claude-api-key` | Anthropic Claude API key for security analysis. <br>*Note*: This key must be enabled for both the Claude API and Claude Code. | None | Yes |
| `comment-pr` | Whether to comment on PRs with findings | `true` | No |
| `upload-results` | Whether to upload results as artifacts | `true` | No |
| `exclude-directories` | Comma-separated list of directories to exclude from scanning | None | No |
| `claude-model` | Claude [model name](https://docs.anthropic.com/en/docs/about-claude/models/overview#model-names) to use. Defaults to Opus 5.6. | `claude-opus-5-6` | No |
| `claudecode-timeout` | Timeout for Claude Code analysis, in minutes | `20` | No |
| `run-every-commit` | Run Claude Code on every commit (skips the cache check). *Warning*: May increase false positives on PRs with many commits. | `false` | No |
| `false-positive-filtering-instructions` | Path to custom false positive filtering instructions text file | None | No |
| `custom-security-scan-instructions` | Path to custom security scan instructions text file to append to audit prompt | None | No |
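
As a sketch of how these inputs combine, the step below keeps findings out of PR comments, uploads them as an artifact, and allows more time for large diffs. The directory names and the timeout value are illustrative assumptions, not recommendations:

```yaml
- uses: anthropics/claude-code-security-review@main
  with:
    claude-api-key: ${{ secrets.CLAUDE_API_KEY }}
    comment-pr: false                     # Do not post findings on the PR
    upload-results: true                  # Keep findings as a workflow artifact
    exclude-directories: vendor,fixtures  # Hypothetical directories, replace with your own
    claudecode-timeout: 30                # Example value in minutes (default is 20)
```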

### Action Outputs

| Output | Description |
|--------|-------------|
| `findings-count` | Total number of security findings |
| `results-file` | Path to the results JSON file |
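
Later steps can read these outputs through the step's `id`. A minimal sketch that fails the job when anything is reported, assuming a hypothetical step id of `review` and a policy that any finding should fail the check:

```yaml
- uses: anthropics/claude-code-security-review@main
  id: review  # Hypothetical id, used to reference the outputs below
  with:
    claude-api-key: ${{ secrets.CLAUDE_API_KEY }}

- name: Fail on security findings
  # Assumed policy: any finding fails the job
  if: steps.review.outputs.findings-count > 0
  env:
    FINDINGS_COUNT: ${{ steps.review.outputs.findings-count }}
    RESULTS_FILE: ${{ steps.review.outputs.results-file }}
  run: |
    echo "::error::$FINDINGS_COUNT security finding(s) reported, see $RESULTS_FILE"
    exit 1
```

Passing the outputs through `env` keeps them from being expanded directly into the shell script.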

## How It Works

### Architecture

```
claudecode/
├── github_action_audit.py  # Main audit script for GitHub Actions
├── prompts.py              # Security audit prompt templates
├── findings_filter.py      # False positive filtering logic
├── claude_api_client.py    # Claude API client for false positive filtering
├── json_parser.py          # Robust JSON parsing utilities
├── requirements.txt        # Python dependencies
├── test_*.py               # Test suites
└── evals/                  # Eval tooling to test Claude Code on arbitrary PRs
```

### Workflow

1. **PR Analysis**: When a pull request is opened, Claude analyzes the diff to determine what changed
2. **Contextual Review**: Claude examines the changes in context to understand their purpose and security implications
3. **Finding Generation**: Each security issue is reported with an explanation, a severity rating, and remediation guidance
4. **False Positive Filtering**: Low-impact and false-positive-prone findings are removed to reduce noise
5. **PR Comments**: Findings are posted as review comments on the specific lines of code
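
The sketch below maps these steps onto workflow settings. It spells out GitHub's default `pull_request` event types and assumes you want every push to the PR reviewed, so it sets `run-every-commit` to skip the cache check:

```yaml
name: Security Review

permissions:
  pull-requests: write  # Step 5: post review comments
  contents: read        # Steps 1 and 2: read the code under review

on:
  pull_request:
    types: [opened, synchronize, reopened]  # GitHub's defaults, listed for clarity

jobs:
  security:
    runs-on: ubuntu-latest
    steps:
      - uses: actions/checkout@v4
        with:
          ref: ${{ github.event.pull_request.head.sha || github.sha }}
          fetch-depth: 2

      - uses: anthropics/claude-code-security-review@main
        with:
          claude-api-key: ${{ secrets.CLAUDE_API_KEY }}
          run-every-commit: true  # Assumption: each push should be reviewed again
```

The trade-off is the one noted for `run-every-commit`: PRs with many commits may see more false positives.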

## Security Analysis Capabilities

### Types of Vulnerabilities Detected

- **Injection Attacks**: SQL injection, command injection, LDAP injection, XPath injection, NoSQL injection, XXE
- **Authentication & Authorization**: Broken authentication, privilege escalation, insecure direct object references, bypass logic, session flaws
- **Data Exposure**: Hardcoded secrets, sensitive data logging, information disclosure, PII handling violations
- **Cryptographic Issues**: Weak algorithms, improper key management, insecure random number generation
- **Input Validation**: Missing validation, improper sanitization, buffer overflows
- **Business Logic Flaws**: Race conditions, time-of-check-time-of-use (TOCTOU) issues
- **Configuration Security**: Insecure defaults, missing security headers, permissive CORS
- **Supply Chain**: Vulnerable dependencies, typosquatting risks
- **Code Execution**: RCE via deserialization, pickle injection, eval injection
- **Cross-Site Scripting (XSS)**: Reflected, stored, and DOM-based XSS

### False Positive Filtering

To focus on high-impact vulnerabilities, the tool automatically excludes several low-impact or false-positive-prone categories of findings:
- Denial of Service vulnerabilities
- Rate limiting concerns
- Memory/CPU exhaustion issues
- Generic input validation without proven impact
- Open redirect vulnerabilities

You can tune the filtering to a project's security goals with the `false-positive-filtering-instructions` input.
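
A minimal sketch of pointing the action at custom filtering rules. The file path is hypothetical, and it is assumed to be resolved relative to the checked-out repository:

```yaml
- uses: anthropics/claude-code-security-review@main
  with:
    claude-api-key: ${{ secrets.CLAUDE_API_KEY }}
    # Hypothetical path to a text file committed to your repository
    false-positive-filtering-instructions: .github/false-positive-filtering.txt
```

Check the [`docs/`](docs/) folder for the expected file contents and for how custom rules interact with the defaults listed above.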

### Benefits Over Traditional SAST

- **Contextual Understanding**: Understands code semantics and intent, not just patterns
- **Lower False Positives**: AI-powered analysis reduces noise by understanding when code is actually vulnerable
- **Detailed Explanations**: Provides clear explanations of why something is a vulnerability and how to fix it
- **Customizable**: Can be tailored to organization-specific security requirements

## Installation & Setup

### GitHub Actions

Follow the [Quick Start](#quick-start) guide above. The action installs all dependencies automatically.

### Local Development

To run the security scanner locally against a specific PR, see the [evaluation framework documentation](claudecode/evals/README.md).

<a id="security-review-slash-command"></a>

## Claude Code Integration: /security-review Command 

Claude Code ships with a `/security-review` [slash command](https://docs.anthropic.com/en/docs/claude-code/slash-commands) that provides the same security analysis as the GitHub Action, directly in your Claude Code development environment. Run `/security-review` to review all pending changes.

### Customizing the Command

The default `/security-review` command is designed to work well in most cases, but you can customize it for your security needs:

1. Copy the [`security-review.md`](https://github.com/anthropics/claude-code-security-review/blob/main/.claude/commands/security-review.md?plain=1) file from this repository to your project's `.claude/commands/` folder.
2. Edit `security-review.md` to customize the analysis. For example, you could add organization-specific directions to the false positive filtering instructions.

## Custom Scanning Configuration

You can also configure custom scanning and false positive filtering instructions. See the [`docs/`](docs/) folder for details.
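
For example, extra scan instructions are supplied as a text file that is appended to the audit prompt. This sketch writes the file inside the job so its contents are visible here; the file name, the category and both instructions are hypothetical:

```yaml
- name: Write custom scan instructions
  # Hypothetical file name and instructions, replace with your own
  run: |
    cat > scan-instructions.txt <<'EOF'
    **Access Control:**
    - Database queries that are not scoped to the current tenant
    - New HTTP endpoints that skip the shared authorization check
    EOF

- uses: anthropics/claude-code-security-review@main
  with:
    claude-api-key: ${{ secrets.CLAUDE_API_KEY }}
    custom-security-scan-instructions: scan-instructions.txt
```

These steps belong after `actions/checkout`. Committing the file to the repository instead keeps longer instructions out of the workflow.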

## Testing

Run the test suite to validate functionality:

```bash
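cd claude-code-security-review
# Install dependencies (pytest is listed in case requirements.txt omits it)
pip install -r claudecode/requirements.txt pytest
# Run all tests
pytest claudecode -v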
```

## Support

For issues or questions:
- Open an issue in this repository
- Check the [GitHub Actions logs](https://docs.github.com/en/actions/monitoring-and-troubleshooting-workflows/viewing-workflow-run-history) for debugging information

## License

MIT License. See the [LICENSE](LICENSE) file for details.
